# Enterprise-Managed Authorization
Source: https://modelcontextprotocol.io/extensions/auth/enterprise-managed-authorization

Centralized access control for MCP in enterprise environments via identity providers

The Enterprise-Managed Authorization extension (`io.modelcontextprotocol/enterprise-managed-authorization`) enables organizations to control MCP server access centrally through their existing identity provider (IdP). Instead of each employee authorizing each MCP server individually, the organization's IT or security team manages access policies in one place.

> [Specification](https://github.com/modelcontextprotocol/ext-auth/blob/main/specification/stable/enterprise-managed-authorization/2026-07-28/enterprise-managed-authorization.mdx)
>
> Full technical specification for the Enterprise-Managed Authorization
> extension.

## What it is

In a standard MCP deployment, each user independently authorizes an MCP client to access each MCP server. This user-driven model suits consumer applications because it gives individuals control over which clients can access their data.

In enterprise environments, this model creates friction and security gaps:

* Employees have to understand the authorization details of every MCP server their organization uses
* Security teams can't enforce consistent access policies if each user authorizes independently
* Onboarding new employees requires them to manually authorize dozens of services
* Offboarding requires revoking access across every service individually

Enterprise-Managed Authorization addresses these problems by making the organization's IdP the authoritative decision-maker. The IdP controls which MCP servers employees can access, and under what conditions. Employees authenticate with their corporate identity (the same credentials they use for email, Slack, and other work tools), and the IdP grants or denies MCP server access based on organizational policy.

## When to use it

Use Enterprise-Managed Authorization when:

* **Deploying MCP in a corporate environment** where IT manages access to all business applications
* **Enforcing organizational access policies**: you need to ensure only authorized employees access specific MCP servers
* **Centralizing access control**: you want to add or revoke access to MCP servers from a single admin console
* **Meeting compliance requirements**: your organization needs an auditable authorization trail for all MCP server access
* **Simplifying employee experience**: employees should access MCP tools with their existing corporate SSO credentials, without per-service authorization flows

## How it works

The extension establishes a delegated authorization flow in which the enterprise IdP acts as an intermediary between the MCP client and the MCP server. The MCP client first requests an Identity Assertion JWT Authorization Grant (ID-JAG) from the enterprise IdP, then exchanges the ID-JAG for an access token at the MCP server's Authorization Server:

```mermaid theme={null}
sequenceDiagram
    participant UA as Browser
    participant C as MCP Client
    participant IdP as Enterprise IdP
    participant MAS as MCP Authorization Server
    participant MRS as MCP Resource Server

    C-->>UA: Redirect to IdP
    UA->>IdP: Redirect to IdP
    Note over IdP: User Logs In
    IdP-->>UA: IdP Authorization Code
    UA->>C: IdP Authorization Code
    C->>IdP: Token Request with IdP Authorization Code
    IdP-->>C: ID Token

    note over C: User is logged<br/>in to MCP Client.<br/>Client stores ID Token.

    C->>IdP: Exchange ID Token for ID-JAG
    note over IdP: Evaluate Policy
    IdP-->>C: Responds with ID-JAG
    C->>MAS: Token Request with ID-JAG
    note over MAS: Validate ID-JAG
    MAS-->>C: MCP Access Token

    loop
    C->>MRS: Call MCP API with Access Token
    MRS-->>C: MCP Response with Data
    end

```
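
The client's side of the diagram, from the stored ID Token onward, can be sketched as follows. This is a minimal illustration of the ordering only: `EnterpriseSession`, its three callables, and the stub token values are hypothetical names rather than part of any MCP SDK, and token expiry is left out.

```python
from dataclasses import dataclass
from typing import Callable, Optional


@dataclass
class EnterpriseSession:
    """Hypothetical client state for one signed-in user and one MCP server."""

    id_token: str  # stored after the user logs in at the IdP
    request_id_jag: Callable[[str], str]  # IdP: ID Token -> ID-JAG
    request_access_token: Callable[[str], str]  # MCP AS: ID-JAG -> access token
    call_mcp: Callable[[str, str], dict]  # resource server: (token, method) -> result
    access_token: Optional[str] = None

    def call(self, method: str) -> dict:
        # Run the two exchanges once, then reuse the access token for later calls.
        if self.access_token is None:
            id_jag = self.request_id_jag(self.id_token)
            self.access_token = self.request_access_token(id_jag)
        return self.call_mcp(self.access_token, method)


# Hypothetical stubs that record which party is contacted and with which token.
steps = []


def fake_idp(id_token: str) -> str:
    steps.append(("idp", id_token))
    return "id-jag"


def fake_authorization_server(id_jag: str) -> str:
    steps.append(("as", id_jag))
    return "access-token"


def fake_resource_server(access_token: str, method: str) -> dict:
    steps.append(("mcp", access_token))
    return {"method": method}


session = EnterpriseSession(
    "id-token", fake_idp, fake_authorization_server, fake_resource_server
)
session.call("tools/list")
session.call("tools/call")
```

Each token goes to exactly one party: the ID Token to the IdP, the ID-JAG to the MCP Authorization Server, and the access token to the MCP Resource Server.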

Key aspects of the flow:

1. **Centralized policy**: The enterprise IdP maintains a registry of approved MCP servers and the access policies for each. Administrators configure these in their existing identity management tools.

2. **Single sign-on**: Employees authenticate with their corporate credentials once. The IdP then issues ID-JAGs for approved MCP servers, and the client exchanges them for access tokens without additional per-server authorization prompts.

3. **Policy enforcement**: The IdP evaluates access policies (group membership, role assignments, conditional access rules) before issuing an ID-JAG. If the employee lacks authorization, the IdP returns an error and the MCP client never receives a token for that server.

4. **Centralized revocation**: When an administrator revokes an employee's access, the IdP stops issuing ID-JAGs for that employee to any MCP client. Access tokens already issued keep working until they expire or are revoked.
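
A small model can show how policy enforcement and revocation interact. This sketch assumes a policy based on group membership alone; `IdpPolicy`, `AccessToken`, the server URL, the group names, and the 300-second lifetime are all hypothetical, and real IdPs evaluate richer rules.

```python
from dataclasses import dataclass, field


@dataclass
class IdpPolicy:
    """Hypothetical IdP policy store using group membership only."""

    allowed_groups: dict[str, set[str]]  # approved server -> groups with access
    user_groups: dict[str, set[str]]  # employee -> groups they belong to
    revoked: set[str] = field(default_factory=set)

    def may_issue_id_jag(self, user: str, server: str) -> bool:
        if user in self.revoked:
            return False
        # A server missing from the registry has no allowed groups, so it is denied.
        allowed = self.allowed_groups.get(server, set())
        return bool(allowed & self.user_groups.get(user, set()))


@dataclass(frozen=True)
class AccessToken:
    """Hypothetical access token, checked without consulting the IdP."""

    user: str
    expires_at: int  # seconds on an illustrative clock

    def is_valid(self, now: int) -> bool:
        return now < self.expires_at


SERVER = "https://mcp.example.com"  # hypothetical resource identifier
policy = IdpPolicy({SERVER: {"engineering"}}, {"alice": {"engineering"}})

allowed_before = policy.may_issue_id_jag("alice", SERVER)  # True
token = AccessToken("alice", expires_at=300)  # issued at t=0, assumed 300 s lifetime

policy.revoked.add("alice")  # the administrator revokes access
allowed_after = policy.may_issue_id_jag("alice", SERVER)  # False
still_valid = token.is_valid(now=200)  # True: the existing token has not expired
expired = not token.is_valid(now=300)  # True
```

Because the existing token outlives the revocation, shorter access token lifetimes narrow the window in which a revoked employee keeps access.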

## Implementation guide

### For MCP clients

To support Enterprise-Managed Authorization, your client must:

1. **Declare support** in its per-request capabilities:

```jsonc theme={null}
{
  "jsonrpc": "2.0",
  "id": 1,
  "method": "...",
  "params": {
    // Other fields...
    "_meta": {
      // Other fields...
      "io.modelcontextprotocol/clientCapabilities": {
        "extensions": {
          "io.modelcontextprotocol/enterprise-managed-authorization": {},
        },
      },
    },
  },
}
```

2. **Support SSO**: let users authenticate to the MCP client through the enterprise IdP. Save the Identity Assertion (either an OpenID Connect ID Token or a SAML assertion) issued during login for later use.

3. **Handle ID-JAGs**: request an ID-JAG from the enterprise IdP's token endpoint using the previously obtained Identity Assertion. This is a Token Exchange ([RFC 8693](https://datatracker.ietf.org/doc/html/rfc8693)) request with these parameters:

   * `grant_type`: `urn:ietf:params:oauth:grant-type:token-exchange`, as RFC 8693 requires for every token exchange
   * `requested_token_type`: `urn:ietf:params:oauth:token-type:id-jag`
   * `subject_token` and `subject_token_type`: the Identity Assertion and its type. SAML clients can instead exchange the assertion for a Refresh Token and send that.
   * `audience`: the issuer identifier of the MCP Authorization Server
   * `resource` (optional): the resource identifier of the MCP Server. If it is included, the access token issued for the ID-JAG is audience-restricted to that MCP Server. If it is omitted, the behavior depends on the authorization server, which can, for example, use a default resource or reject the request with an [`invalid_target`](https://datatracker.ietf.org/doc/html/rfc8707#section-2) error.

   Then exchange the ID-JAG for an access token at the MCP Authorization Server's token endpoint, using the `urn:ietf:params:oauth:grant-type:jwt-bearer` grant with the ID-JAG in the `assertion` parameter. Do not redirect the user to the MCP Authorization Server's authorization endpoint.

4. **Support organization configuration**: allow administrators to configure the enterprise IdP's endpoints, typically via organization-level settings rather than per-user settings.

5. **Respect token scopes**: tokens obtained through the enterprise IdP may carry different scope restrictions than tokens from standard MCP authorization. Handle scope errors gracefully, for example by telling the user that their organization manages this access.
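
The two token requests in the steps above might look like this minimal sketch, assuming the Identity Assertion is an ID Token. The `grant_type`, `subject_token_type`, and `assertion` parameters, and reading the issued token from the `access_token` response field, follow RFC 8693 and RFC 7523. `OrgConfig`, `TokenError`, and the function names are hypothetical, and client authentication at both endpoints is omitted.

```python
import json
from dataclasses import dataclass
from typing import Callable, Optional
from urllib.error import HTTPError
from urllib.parse import urlencode
from urllib.request import Request, urlopen


@dataclass(frozen=True)
class OrgConfig:
    """Hypothetical organization-level settings supplied by an administrator."""

    idp_token_endpoint: str
    as_issuer: str  # issuer identifier of the MCP Authorization Server
    as_token_endpoint: str


class TokenError(Exception):
    """Carries an OAuth error code such as invalid_scope or invalid_target."""


def post_form(url: str, form: dict) -> dict:
    # urllib sends a bytes body as application/x-www-form-urlencoded by default.
    request = Request(url, data=urlencode(form).encode())
    try:
        with urlopen(request, timeout=10) as response:
            return json.load(response)
    except HTTPError as err:
        return json.load(err)  # OAuth error responses have a JSON body


def issued_token(response: dict) -> str:
    if "error" in response:
        raise TokenError(response["error"])
    return response["access_token"]


def get_access_token(
    config: OrgConfig,
    id_token: str,
    resource: Optional[str] = None,
    post: Callable[[str, dict], dict] = post_form,
) -> str:
    # Assumption: client authentication is handled elsewhere and not shown here.
    # Step 1: exchange the ID Token for an ID-JAG at the enterprise IdP.
    exchange = {
        "grant_type": "urn:ietf:params:oauth:grant-type:token-exchange",
        "requested_token_type": "urn:ietf:params:oauth:token-type:id-jag",
        "subject_token": id_token,
        "subject_token_type": "urn:ietf:params:oauth:token-type:id_token",
        "audience": config.as_issuer,
    }
    if resource is not None:  # optional: restricts the access token to this server
        exchange["resource"] = resource
    id_jag = issued_token(post(config.idp_token_endpoint, exchange))

    # Step 2: present the ID-JAG to the MCP Authorization Server, with no redirect.
    grant = {
        "grant_type": "urn:ietf:params:oauth:grant-type:jwt-bearer",
        "assertion": id_jag,
    }
    return issued_token(post(config.as_token_endpoint, grant))
```

If the IdP denies the first request, `TokenError` is raised before the MCP Authorization Server is contacted, and the client can use the error code to choose a message for the user.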

### For MCP servers

To support Enterprise-Managed Authorization:

1. **Use an authorization server that accepts ID-JAGs**. See [Implementation support](#implementation-support).

2. **Integrate with IdP admin APIs** (optional): publish your server's resource descriptor so enterprise administrators can configure access policies in their IdP admin console.
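
One way to check whether an authorization server accepts ID-JAGs is to look for the two values it advertises in its metadata. This minimal sketch assumes the metadata document has already been fetched and parsed; `accepts_id_jags` and the example issuer are hypothetical.

```python
ID_JAG_PROFILE = "urn:ietf:params:oauth:grant-profile:id-jag"
JWT_BEARER_GRANT = "urn:ietf:params:oauth:grant-type:jwt-bearer"


def accepts_id_jags(metadata: dict) -> bool:
    """Hypothetical helper: True only if both values are advertised."""
    profiles = metadata.get("authorization_grant_profiles_supported", [])
    grant_types = metadata.get("grant_types_supported", [])
    return ID_JAG_PROFILE in profiles and JWT_BEARER_GRANT in grant_types


# Hypothetical metadata, trimmed to the relevant fields.
metadata = {
    "issuer": "https://as.example.com",
    "authorization_grant_profiles_supported": [ID_JAG_PROFILE],
    "grant_types_supported": ["authorization_code", JWT_BEARER_GRANT],
}
supported = accepts_id_jags(metadata)  # True
```

The check requires both fields because the JWT bearer grant is also used for other kinds of assertions, so it does not imply ID-JAG support on its own.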

### For MCP Authorization Servers

1. **Advertise support**: add `urn:ietf:params:oauth:grant-profile:id-jag` to `authorization_grant_profiles_supported` and `urn:ietf:params:oauth:grant-type:jwt-bearer` to `grant_types_supported` in your metadata.

2. **Validate ID-JAGs** issued by the enterprise IdP. This typically means validating JWT signatures against the IdP's JWKS endpoint and checking the token's audience, issuer, and expiration.

3. **Map IdP claims to permissions**: ID-JAGs carry claims that identify the employee (the subject) and describe what the employee can access (scope and resource information). Base your authorization logic on these claims.

4. **Handle Account Linking** - ID-JAG tokens will always contain a subject claim and may additionally contain an email claim that can be used to link the enterprise identity to an existing account in your system. Use the subject claim as the primary stable identifier for the user, and fall back to the email claim for matching against pre-existing accounts that were created before enterprise-managed authorization was configured.
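
The claim checks, scope mapping, and account linking above can be sketched as follows. The sketch assumes a JWT library has already verified the signature against the IdP's JWKS, that scopes arrive as a space-separated `scope` claim, and that the email arrives in an `email` claim. All function and class names are hypothetical, and the ID-JAG draft revision you target may require further checks.

```python
from dataclasses import dataclass, field


class InvalidGrant(Exception):
    """Hypothetical error, reported to the client as invalid_grant."""


def check_claims(claims: dict, trusted_idps: set, own_issuer: str, now: float) -> None:
    # Assumption: `claims` come from a JWT whose signature is already verified.
    if claims.get("iss") not in trusted_idps:
        raise InvalidGrant("untrusted issuer")
    aud = claims.get("aud")
    audiences = aud if isinstance(aud, list) else [aud]  # aud may be a string or list
    if own_issuer not in audiences:
        raise InvalidGrant("wrong audience")
    exp = claims.get("exp")
    if not isinstance(exp, (int, float)) or now >= exp:
        raise InvalidGrant("expired")
    if not claims.get("sub"):
        raise InvalidGrant("missing subject")


def granted_scopes(claims: dict, supported: set) -> set:
    # Assumption: grant only scopes that the IdP allowed and this server supports.
    return set(claims.get("scope", "").split()) & supported


@dataclass
class AccountStore:
    """Hypothetical in-memory account store."""

    unlinked_by_email: dict  # email -> account created before enterprise setup
    linked: dict = field(default_factory=dict)  # (iss, sub) -> account

    def resolve(self, claims: dict) -> str:
        key = (claims["iss"], claims["sub"])
        if key not in self.linked:
            # First sign-in: claim a pre-existing account by email, at most once.
            existing = self.unlinked_by_email.pop(claims.get("email"), None)
            self.linked[key] = existing or f"new-account-{len(self.linked) + 1}"
        return self.linked[key]


# Hypothetical verified claims.
claims = {
    "iss": "https://idp.example.com",
    "aud": "https://as.example.com",
    "sub": "user-123",
    "exp": 1000,
    "email": "alice@example.com",
    "scope": "files:read admin",
}
check_claims(claims, {"https://idp.example.com"}, "https://as.example.com", now=900)
scopes = granted_scopes(claims, {"files:read", "files:write"})  # {"files:read"}
store = AccountStore({"alice@example.com": "acct-7"})
account = store.resolve(claims)  # "acct-7"
```

The store keys on issuer and subject together, since two IdPs can use the same subject value for different people. Once linked, the account stays attached to that key even if the employee's email changes.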

## Client support

> [!NOTE]
>
> Support for this extension varies by client. Extensions are opt-in and never active by default.

Check the [client matrix](/extensions/client-matrix) for current implementation status across MCP clients. Besides support in the MCP client application itself, Enterprise-Managed Authorization typically requires client-level setup by the organization's IT team.

## Implementation support

> [!NOTE]
>
> This list is not comprehensive. It records documented support only, so a missing product or an empty cell does not mean that a role is unsupported.

Two products take part in the flow besides the MCP client: the enterprise IdP that issues the
ID-JAG, and the MCP server's authorization server that accepts it and returns an access token. One
product can fill both roles. The table lists products with public documentation for at least one
role and uses the vendor's own release label: **Available** (in a production release with no
pre-release label), **Early access** (gated by plan, environment, or request), and **Experimental**
(the vendor's pre-release label).

The IETF OAuth working group defines ID-JAG in
[draft-ietf-oauth-identity-assertion-authz-grant](https://datatracker.ietf.org/doc/draft-ietf-oauth-identity-assertion-authz-grant/).
Implementations track different draft revisions, so check each vendor's documentation for the
revision it targets.

| Product | Issues ID-JAGs | Accepts ID-JAGs | Notes |
| - | - | - | - |
| [Athenz](https://github.com/AthenZ/athenz/blob/master/docs/zts_token_exchange_requirements.md) | Available | Available | Open source. ZTS issues ID-JAGs through token exchange and accepts them through the JWT bearer grant. |
| [Auth0](https://auth0.com/docs/ai-agents-mcp/cross-app-access) | | Early access | Cross App Access for Resource Apps, early access on Enterprise, B2B Pro, and B2B Essential plans. Auth0 validates ID-JAGs from an external OIDC or SAML enterprise connection. |
| [AuthPlane](https://github.com/authplane/authserver/blob/main/docs/guides/federation/enterprise-managed-auth-xaa.md) | | Available | Self-hosted authorization server for MCP. Accepts ID-JAGs through the JWT bearer grant, enabled by default since v0.2.0. |
| [Descope](https://docs.descope.com/agentic-identity-hub/enterprise-managed-authorization/validate-id-jags) | Available | Available | Agentic Identity Hub [issues ID-JAGs](https://docs.descope.com/agentic-identity-hub/enterprise-managed-authorization/issue-id-jags) for agents through token exchange. As the MCP server's authorization server, Descope validates ID-JAGs against per-tenant trusted issuers and returns Descope access tokens. |
| [Janssen Project](https://docs.jans.io/stable/janssen-server/auth-server/endpoints/identity-assertion-authz-grant/) | Available | Available | Since 2.2.0, off by default behind the `identity_assertion_authz_grant` feature flag, targeting draft revision 04. |
| [Keycloak](https://www.keycloak.org/securing-apps/identity-assertion-jwt-authorization-grant) | | Experimental | Accepting role since 26.7.0 behind the `identity-assertion-jwt` feature flag. The guide targets draft revision 01. |
| [Okta](https://developer.okta.com/docs/concepts/xaa/) | Available | Available | Cross App Access (XAA). [Issuing](https://developer.okta.com/docs/guides/xaa-agent-to-app/main/) is included in Okta SSO for Identity Engine orgs, capped at 250 ID-JAGs per user per resource app per month. Higher volume requires Okta for AI Agents. [Custom authorization servers](https://developer.okta.com/docs/guides/ai-agent-token-exchange/authserver/main/) accept Okta-issued ID-JAGs through the JWT bearer grant with Okta for AI Agents. |
| [Ping Identity](https://docs.pingidentity.com/pingfederate/13.1/release_notes/pf_release_notes_131.html#identity-assertion-jwt-authorization-grant-id-jag) | Available | Available | PingFederate 13.1 and later. Issues ID-JAGs through token exchange on an SP connection and [accepts them](https://docs.pingidentity.com/pingfederate/13.1/administrators_reference_guide/pf_configuring_oauth_assertion_grant_idp_connection.html) on an OAuth assertion grant IdP connection. |
| [Scalekit](https://docs.scalekit.com/mcp/auth-methods/xaa/) | | Early access | Enterprise plan. Scalekit enables XAA per workspace on request. |
| [Stytch](https://stytch.com/docs/connected-apps/guides/cross-app-access) | | Available | Connected Apps in B2B projects exchange an ID-JAG from an external workforce IdP for a Stytch access token through the JWT bearer grant. |
| [ThunderID](https://thunderid.dev/docs/use-cases/ai-agents/mcp-authorization/enterprise-managed-authorization/) | Available | Available | Open-source IAM project of LF Decentralized Trust, 1.0 and later. Ships a dedicated Enterprise-Managed Authorization guide covering both roles. |
| [WorkOS AuthKit](https://workos.com/docs/authkit/mcp#cross-app-access) | | Early access | WorkOS enables Cross App Access per environment on request, with no server code changes needed after that. Not supported with Standalone MCP Auth. |

Server frameworks that accept ID-JAGs include Cloudflare's
[`workers-oauth-provider`](https://github.com/cloudflare/workers-oauth-provider) (experimental
`enterpriseManagedAuthorization` option since 0.7.0) and
[FastMCP](https://gofastmcp.com/servers/auth/oauth-proxy#identity-assertion-sep-990) 4.0 and later
(beta). The [Cross-App Access directory on oauth.net](https://oauth.net/cross-app-access/)
is a community list that also covers requesting applications. For MCP client support, see the
[client matrix](/extensions/client-matrix).

## Related resources

> [ext-auth repository](https://github.com/modelcontextprotocol/ext-auth)
>
> Source code and reference implementations

> [Full specification](https://github.com/modelcontextprotocol/ext-auth/blob/main/specification/stable/enterprise-managed-authorization/2026-07-28/enterprise-managed-authorization.mdx)
>
> Technical specification with normative requirements

> [SEP-990](/seps/990-enable-enterprise-idp-policy-controls-during-mcp-o)
>
> Original proposal: Enable Enterprise IdP Policy Controls

> [MCP Authorization](/specification/latest/basic/authorization)
>
> Core MCP authorization specification