# OAuth Client Credentials
Source: https://modelcontextprotocol.io/extensions/auth/oauth-client-credentials

Machine-to-machine authentication for MCP using the OAuth 2.0 client credentials flow

The OAuth Client Credentials extension (`io.modelcontextprotocol/oauth-client-credentials`) adds support for the [OAuth 2.0 client credentials flow](https://datatracker.ietf.org/doc/html/rfc6749#section-4.4) to MCP. This enables automated systems to connect to MCP servers without interactive user authorization.

> [card] [Specification](https://github.com/modelcontextprotocol/ext-auth/blob/main/specification/stable/oauth-client-credentials/2026-07-28/oauth-client-credentials.mdx)
>
> Full technical specification for the OAuth Client Credentials extension.

## What it is

The standard MCP authorization flow requires a user to approve access interactively: a browser opens, and the user logs in and grants permission. That works well for humans but breaks down when no user is present.

The OAuth Client Credentials extension solves this by letting a client authenticate using application-level credentials (a client ID and secret, or a signed JWT assertion) rather than delegated user credentials. The client proves its identity directly to the authorization server, which issues an access token without requiring a browser redirect or user interaction.

## When to use it

Use OAuth Client Credentials when:

* **Background services** need to call MCP tools on a schedule or in response to events, without a user present
* **CI/CD pipelines** invoke MCP servers as part of automated build, test, or deployment workflows
* **Server-to-server integrations** connect two backend systems where there's no end user involved
* **Daemon processes** or long-running workers need persistent access to MCP resources

If your integration has a human user who should explicitly authorize access, use the standard MCP authorization flow instead.

## How it works

The extension supports two credential formats:

### JWT Bearer Assertions (recommended)

Defined in [RFC 7523](https://datatracker.ietf.org/doc/html/rfc7523), JWT Bearer Assertions let the client sign a short-lived JWT with its private key and present it to the token endpoint as proof of identity. The authorization server validates the signature using the client's registered public key.

```mermaid theme={null}
sequenceDiagram
    participant Client
    participant AS as Authorization Server
    participant MCP as MCP Server

    Client->>AS: POST /token<br/>grant_type=client_credentials<br/>client_assertion_type=urn:ietf:params:<br/>oauth:client-assertion-type:jwt-bearer<br/>client_assertion=<signed JWT><br/>resource=<MCP server URI>
    AS-->>Client: access_token
    Client->>MCP: MCP request (Bearer token)
```
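The diagram wraps the `client_assertion_type` URN across two lines for layout, but on the wire it is a single value. As a minimal sketch, the form-encoded body of that `POST /token` request could be built as follows. The helper name `assertion_request_body` and the placeholder JWT are hypothetical; the parameter names come from the diagram.

```python
from urllib.parse import urlencode

# One unbroken URN, as defined by RFC 7523 for JWT client authentication.
ASSERTION_TYPE = "urn:ietf:params:oauth:client-assertion-type:jwt-bearer"


def assertion_request_body(signed_jwt: str, resource: str) -> str:
    """Hypothetical helper: encode the token request form body."""
    return urlencode(
        {
            "grant_type": "client_credentials",
            "client_assertion_type": ASSERTION_TYPE,
            "client_assertion": signed_jwt,
            "resource": resource,  # URI of the MCP server the token is for
        }
    )


# Placeholder string standing in for a real signed JWT.
body = assertion_request_body(
    "header.payload.signature", "https://mcp.example.com/mcp"
)
```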

The JWT assertion typically includes:

* `iss`: Client ID (the issuer)
* `sub`: Client ID (subject being authenticated)
* `aud`: Authorization server issuer identifier (the `issuer` value from its metadata), as the only value. [RFC 10070](https://www.rfc-editor.org/rfc/rfc10070.html) disallows the token endpoint URL, which RFC 7523 permitted
* `exp`: Expiration time
* `iat`: Issued-at time
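The claims listed above can be sketched in code, along with the `header.payload` string that the private key signs. The helper names are hypothetical, and the `RS256` algorithm and 300-second lifetime are borrowed from the SDK samples on this page. The signature step is left out on the assumption that a JWT library performs it.

```python
import base64
import json
import time


def b64url(data: bytes) -> str:
    """Base64url without padding, the encoding JWT segments use."""
    return base64.urlsafe_b64encode(data).rstrip(b"=").decode("ascii")


def assertion_claims(
    client_id: str, as_issuer: str, now: int, lifetime: int = 300
) -> dict:
    """Hypothetical helper: build the assertion payload."""
    return {
        "iss": client_id,
        "sub": client_id,
        "aud": as_issuer,  # Issuer identifier, not the token endpoint URL
        "iat": now,
        "exp": now + lifetime,  # Both times are seconds since the Unix epoch
    }


def signing_input(claims: dict) -> str:
    """Hypothetical helper: the unsigned header.payload portion of the JWT."""
    header = {"alg": "RS256", "typ": "JWT"}  # Assumes an RSA key pair
    return ".".join(
        b64url(json.dumps(part, separators=(",", ":")).encode("utf-8"))
        for part in (header, claims)
    )


claims = assertion_claims(
    "my-service", "https://auth.example.com", int(time.time())
)
unsigned = signing_input(claims)
```

A short `lifetime` limits how long an intercepted assertion stays usable.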

### Client Secrets

For simpler deployments, the extension also supports the standard client credentials flow using a `client_id` and `client_secret`. The client sends its credentials directly to the authorization server's token endpoint and receives an access token in return.

```mermaid theme={null}
sequenceDiagram
    participant Client
    participant AS as Authorization Server
    participant MCP as MCP Server

    Client->>AS: POST /token<br/>grant_type=client_credentials<br/>client_id + client_secret<br/>resource=<MCP server URI>
    AS-->>Client: access_token
    Client->>MCP: MCP request (Bearer token)
```
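The diagram does not fix how the ID and secret travel. One option, sketched here, is HTTP Basic authentication as described in RFC 6749, Section 2.3.1; whether your authorization server expects this or credentials in the form body is an assumption to check. The helper name `secret_token_request` is hypothetical.

```python
import base64
from urllib.parse import quote_plus, urlencode


def secret_token_request(
    client_id: str, client_secret: str, resource: str
) -> tuple[dict[str, str], str]:
    """Hypothetical helper: return (headers, body) for POST /token."""
    # RFC 6749 form-encodes each value before joining them for Basic auth,
    # so a ":" inside either value cannot be mistaken for the separator.
    pair = f"{quote_plus(client_id)}:{quote_plus(client_secret)}"
    credentials = base64.b64encode(pair.encode("ascii")).decode("ascii")
    headers = {
        "Authorization": f"Basic {credentials}",  # Assumes Basic auth is accepted
        "Content-Type": "application/x-www-form-urlencoded",
    }
    body = urlencode({"grant_type": "client_credentials", "resource": resource})
    return headers, body


# "s3cr3t" is a placeholder; load the real value from a secrets manager.
headers, body = secret_token_request(
    "my-service", "s3cr3t", "https://mcp.example.com/mcp"
)
```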

> [!WARNING]
>
> Client secrets are **long-lived credentials** that grant access without user interaction. If a secret is leaked, an attacker can silently authenticate as your application until the secret is rotated. To reduce risk:
>
> * Store secrets in a secrets manager, never in source code or environment files checked into version control.
> * Rotate secrets on a regular schedule and immediately after any suspected compromise.
> * Scope credentials to the minimum permissions required.
> * Prefer JWT assertions when possible: they are short-lived, and the signing key never leaves the client.

## Implementation guide

### For MCP clients

To use the OAuth Client Credentials extension, your client must:

**1. Declare support**

Include the extension in the client capabilities sent with each request:

```jsonc theme={null}
{
  "jsonrpc": "2.0",
  "id": 1,
  "method": "...",
  "params": {
    // Other fields...
    "_meta": {
      // Other fields...
      "io.modelcontextprotocol/clientCapabilities": {
        "extensions": {
          "io.modelcontextprotocol/oauth-client-credentials": {},
        },
      },
    },
  },
}
```
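Because the declaration travels with every request, a client that builds JSON-RPC messages by hand might add it in one place. This minimal sketch merges the entry without overwriting other `_meta` fields or extensions. The helper name `declare_extension` is hypothetical, and `tools/list` is only an example method.

```python
import copy

CAPABILITIES_KEY = "io.modelcontextprotocol/clientCapabilities"
EXTENSION_ID = "io.modelcontextprotocol/oauth-client-credentials"


def declare_extension(request: dict) -> dict:
    """Hypothetical helper: return a copy of request that declares support."""
    result = copy.deepcopy(request)  # Leave the caller's request untouched
    meta = result.setdefault("params", {}).setdefault("_meta", {})
    extensions = meta.setdefault(CAPABILITIES_KEY, {}).setdefault("extensions", {})
    # setdefault keeps any entry the caller already supplied.
    extensions.setdefault(EXTENSION_ID, {})
    return result


# Example method chosen for illustration.
request = declare_extension({"jsonrpc": "2.0", "id": 1, "method": "tools/list"})
```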

**2. Obtain an access token**

Before connecting to the MCP server, request a token from the authorization server using the client credentials grant, passing the MCP server's URI as the `resource` parameter.
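A minimal sketch of this step with the standard library, assuming the token endpoint URL is already known and the client authenticates through form fields such as `client_assertion`. The names `Token`, `parse_token_response`, and `request_token` are hypothetical; the response fields follow RFC 6749, Section 5.1.

```python
import json
import urllib.request
from dataclasses import dataclass
from typing import Optional
from urllib.parse import urlencode


@dataclass
class Token:
    """Hypothetical container for the fields the client needs."""

    access_token: str
    expires_in: Optional[int]  # Seconds; servers may omit it


def parse_token_response(raw: bytes) -> Token:
    """Hypothetical helper: parse a successful token response."""
    data = json.loads(raw)
    # token_type is case-insensitive.
    if str(data.get("token_type", "")).lower() != "bearer":
        raise ValueError("expected a Bearer token")
    return Token(data["access_token"], data.get("expires_in"))


def request_token(token_endpoint: str, form: dict[str, str]) -> Token:
    """Hypothetical helper: POST the form; non-2xx replies raise HTTPError."""
    request = urllib.request.Request(
        token_endpoint,
        data=urlencode(form).encode("ascii"),
        headers={
            "Content-Type": "application/x-www-form-urlencoded",
            "Accept": "application/json",
        },
        method="POST",
    )
    with urllib.request.urlopen(request, timeout=10) as response:
        return parse_token_response(response.read())
```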

**3. Include the token**

Pass the token in the `Authorization` header of HTTP requests to the MCP server:

```
Authorization: Bearer <access_token>
```

**4. Handle token refresh**

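Client credentials tokens typically have shorter lifetimes than user-delegated tokens, and RFC 6749 says the grant should not issue a refresh token. To refresh, repeat the client credentials request and obtain a new access token before the current one expires.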
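One way to sketch this is a small cache that requests a new token shortly before the current one expires. `TokenCache`, the `fetch` callback (assumed to return the token and its `expires_in` value), and the 30-second margin are illustrative assumptions, and the class is not thread-safe.

```python
import time
from typing import Callable, Optional


class TokenCache:
    """Hypothetical cache that renews a token before it expires."""

    def __init__(
        self,
        fetch: Callable[[], tuple[str, float]],  # Returns (token, expires_in)
        margin: float = 30.0,  # Assumed safety margin in seconds
        clock: Callable[[], float] = time.monotonic,
    ) -> None:
        self._fetch = fetch
        self._margin = margin
        self._clock = clock
        self._token: Optional[str] = None
        self._expires_at = 0.0

    def get(self) -> str:
        now = self._clock()
        if self._token is None or now >= self._expires_at - self._margin:
            token, expires_in = self._fetch()
            self._token = token
            # Measuring from before the fetch errs toward renewing early.
            self._expires_at = now + expires_in
        return self._token

    def invalidate(self) -> None:
        """Force a new token on the next call, for example after a 401."""
        self._token = None
```

Calling `get()` before each MCP request keeps the `Authorization` header current without a background timer.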

### For MCP servers

To accept client credentials tokens, your server must complete steps 1 and 2; step 3 is optional:

**1. Validate the token**

On each request, validate the access token and its audience as described in [Token Handling](/specification/latest/basic/authorization#token-handling).
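As a partial sketch, the claim checks might look like this. It assumes the access token is a JWT whose signature a JWT library has already verified; opaque tokens would need a different mechanism such as introspection. `check_claims`, `InvalidToken`, and the 30-second leeway are hypothetical, and the linked specification remains the authority on what to validate.

```python
import time
from typing import Optional


class InvalidToken(Exception):
    """Hypothetical error; a server would typically map it to HTTP 401."""


def check_claims(
    claims: dict,  # Assumed to come from a signature-verified JWT
    issuer: str,
    resource: str,
    now: Optional[float] = None,
    leeway: float = 30.0,  # Assumed allowance for clock skew, in seconds
) -> None:
    """Hypothetical helper: check issuer, audience, and expiry."""
    now = time.time() if now is None else now

    if claims.get("iss") != issuer:
        raise InvalidToken("unexpected issuer")

    # A JWT aud claim may be a single string or an array of strings.
    aud = claims.get("aud")
    audiences = [aud] if isinstance(aud, str) else (aud or [])
    if resource not in audiences:
        raise InvalidToken("token was not issued for this server")

    exp = claims.get("exp")
    if not isinstance(exp, (int, float)) or now > exp + leeway:
        raise InvalidToken("token is expired or has no expiry")
```

The audience check is what stops a token issued for another service from being replayed against this server.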

**2. Check scopes**

Ensure the token includes the required scopes for the requested operation.
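A minimal sketch of a scope check, assuming the token carries a space-delimited `scope` value like the `"read write"` string in the SDK samples. The operation names, the `REQUIRED_SCOPES` mapping, and `missing_scopes` are hypothetical.

```python
# Hypothetical mapping from operation name to the scopes it needs.
REQUIRED_SCOPES: dict[str, set[str]] = {
    "list_records": {"read"},
    "update_record": {"read", "write"},
}


def missing_scopes(granted_scope: str, operation: str) -> set[str]:
    """Hypothetical helper: return the scopes the token lacks."""
    # Unknown operations raise KeyError, so they are never allowed by default.
    required = REQUIRED_SCOPES[operation]
    # Scopes are space-delimited and compared case-sensitively.
    return required - set(granted_scope.split())


missing = missing_scopes("read", "update_record")  # {"write"}
```

A non-empty result would typically become an HTTP 403 response with the `insufficient_scope` error from RFC 6750.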

**3. Advertise support**

Advertising support is optional but recommended for discoverability. To do so, include the extension in the `server/discover` response:

```jsonc theme={null}
{
  "jsonrpc": "2.0",
  "id": 1,
  "result": {
    // Other fields...
    "capabilities": {
      "extensions": {
        "io.modelcontextprotocol/oauth-client-credentials": {},
      },
    },
  },
}
```

## SDK examples

The official TypeScript and Python MCP SDKs provide built-in support for client credentials authentication. Both handle token acquisition and refresh automatically.

**1. Install the SDK**

> [tab] TypeScript
>
> ```bash theme={null}
> npm install @modelcontextprotocol/client
> ```

> [tab] Python
>
> ```bash theme={null}
> pip install mcp
> ```

**2. Create a provider and connect**

Each sample pins the issuer of the authorization server that provisioned the credentials, so the client refuses to send them to any other authorization server the MCP server might advertise.
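The idea behind pinning can be sketched independently of the SDKs; this is not their internal code. It assumes the client has already fetched the list of authorization servers the MCP server advertises and the pinned server's metadata document. `pinned_token_endpoint` is a hypothetical name.

```python
def pinned_token_endpoint(
    expected_issuer: str,
    advertised_issuers: list[str],  # Assumed: what the MCP server advertises
    as_metadata: dict,  # Assumed: metadata fetched for expected_issuer
) -> str:
    """Hypothetical helper: return the only endpoint allowed to get credentials."""
    if expected_issuer not in advertised_issuers:
        raise PermissionError("MCP server does not advertise the pinned issuer")
    # Exact string comparison: no prefix matching or URL normalization.
    if as_metadata.get("issuer") != expected_issuer:
        raise PermissionError("metadata issuer does not match the pinned issuer")
    return as_metadata["token_endpoint"]


endpoint = pinned_token_endpoint(
    "https://auth.example.com",
    ["https://auth.example.com"],
    {
        "issuer": "https://auth.example.com",
        "token_endpoint": "https://auth.example.com/token",  # Example path
    },
)
```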

Choose the credential format that matches your setup:

#### Using a client secret

> [tab] TypeScript
>
> ```typescript theme={null}
> import {
>   Client,
>   ClientCredentialsProvider,
>   StreamableHTTPClientTransport,
> } from "@modelcontextprotocol/client";
>
> const provider = new ClientCredentialsProvider({
>   clientId: "my-service",
>   clientSecret: "s3cr3t", // Placeholder: load from a secrets manager
>   expectedIssuer: "https://auth.example.com",
> });
>
> const client = new Client(
>   { name: "my-service", version: "1.0.0" },
>   { capabilities: {} },
> );
>
> const transport = new StreamableHTTPClientTransport(
>   new URL("https://mcp.example.com/mcp"),
>   { authProvider: provider },
> );
>
> await client.connect(transport);
>
> // Use the client
> const tools = await client.listTools();
> console.log(
>   "Available tools:",
>   tools.tools.map((t) => t.name),
> );
>
> await transport.close();
> ```

> [tab] Python
>
> ```python theme={null}
> import asyncio
>
> import httpx2
>
> from mcp import Client
> from mcp.client.auth.extensions.client_credentials import (
>     ClientCredentialsOAuthProvider,
> )
> from mcp.client.streamable_http import streamable_http_client
> from mcp.shared.auth import OAuthClientInformationFull, OAuthToken
>
>
> class InMemoryTokenStorage:
>     def __init__(self) -> None:
>         self.tokens: OAuthToken | None = None
>         self.client_info: OAuthClientInformationFull | None = None
>
>     async def get_tokens(self) -> OAuthToken | None:
>         return self.tokens
>
>     async def set_tokens(self, tokens: OAuthToken) -> None:
>         self.tokens = tokens
>
>     async def get_client_info(self) -> OAuthClientInformationFull | None:
>         return self.client_info
>
>     async def set_client_info(self, client_info: OAuthClientInformationFull) -> None:
>         self.client_info = client_info
>
>
> provider = ClientCredentialsOAuthProvider(
>     server_url="https://mcp.example.com/mcp",
>     storage=InMemoryTokenStorage(),
>     client_id="my-service",
>     client_secret="s3cr3t",  # Placeholder: load from a secrets manager
>     scope="read write",
>     issuer="https://auth.example.com",
> )
>
>
> async def main() -> None:
>     async with httpx2.AsyncClient(auth=provider) as http_client:
>         transport = streamable_http_client(
>             "https://mcp.example.com/mcp",
>             http_client=http_client,
>         )
>         async with Client(transport) as client:
>             # Use the client
>             tools = await client.list_tools()
>             print("Available tools:", [t.name for t in tools.tools])
>
>
> if __name__ == "__main__":
>     asyncio.run(main())
> ```

#### Using a JWT private key

> [tab] TypeScript
>
> ```typescript theme={null}
> import {
>   Client,
>   PrivateKeyJwtProvider,
>   StreamableHTTPClientTransport,
> } from "@modelcontextprotocol/client";
>
> const provider = new PrivateKeyJwtProvider({
>   clientId: "my-service",
>   privateKey: process.env.CLIENT_PRIVATE_KEY_PEM,
>   algorithm: "RS256",
>   expectedIssuer: "https://auth.example.com",
> });
>
> const client = new Client(
>   { name: "my-service", version: "1.0.0" },
>   { capabilities: {} },
> );
>
> const transport = new StreamableHTTPClientTransport(
>   new URL("https://mcp.example.com/mcp"),
>   { authProvider: provider },
> );
>
> await client.connect(transport);
>
> // Use the client
> const tools = await client.listTools();
> console.log(
>   "Available tools:",
>   tools.tools.map((t) => t.name),
> );
>
> await transport.close();
> ```

> [tab] Python
>
> ```python theme={null}
> import asyncio
> from pathlib import Path
>
> import httpx2
>
> from mcp import Client
> from mcp.client.auth.extensions.client_credentials import (
>     PrivateKeyJWTOAuthProvider,
>     SignedJWTParameters,
> )
> from mcp.client.streamable_http import streamable_http_client
> from mcp.shared.auth import OAuthClientInformationFull, OAuthToken
>
>
> class InMemoryTokenStorage:
>     def __init__(self) -> None:
>         self.tokens: OAuthToken | None = None
>         self.client_info: OAuthClientInformationFull | None = None
>
>     async def get_tokens(self) -> OAuthToken | None:
>         return self.tokens
>
>     async def set_tokens(self, tokens: OAuthToken) -> None:
>         self.tokens = tokens
>
>     async def get_client_info(self) -> OAuthClientInformationFull | None:
>         return self.client_info
>
>     async def set_client_info(self, client_info: OAuthClientInformationFull) -> None:
>         self.client_info = client_info
>
>
> # Create a signed JWT assertion provider from key parameters
> jwt_params = SignedJWTParameters(
>     issuer="my-service",
>     subject="my-service",
>     signing_key=Path("private_key.pem").read_text(),
>     signing_algorithm="RS256",
>     lifetime_seconds=300,
> )
>
> provider = PrivateKeyJWTOAuthProvider(
>     server_url="https://mcp.example.com/mcp",
>     storage=InMemoryTokenStorage(),
>     client_id="my-service",
>     assertion_provider=jwt_params.create_assertion_provider(),
>     scope="read write",
>     issuer="https://auth.example.com",
> )
>
>
> async def main() -> None:
>     async with httpx2.AsyncClient(auth=provider) as http_client:
>         transport = streamable_http_client(
>             "https://mcp.example.com/mcp",
>             http_client=http_client,
>         )
>         async with Client(transport) as client:
>             # Use the client
>             tools = await client.list_tools()
>             print("Available tools:", [t.name for t in tools.tools])
>
>
> if __name__ == "__main__":
>     asyncio.run(main())
> ```

## Client support

> [!NOTE]
>
> Support for this extension varies by client. Extensions are opt-in and never active by default.

Check the [client matrix](/extensions/client-matrix) for current implementation status across MCP clients.

## Related resources

> [card] [ext-auth repository](https://github.com/modelcontextprotocol/ext-auth)
>
> Source code and reference implementations

> [card] [Full specification](https://github.com/modelcontextprotocol/ext-auth/blob/main/specification/stable/oauth-client-credentials/2026-07-28/oauth-client-credentials.mdx)
>
> Technical specification with normative requirements

> [card] [RFC 6749: Client Credentials Grant](https://datatracker.ietf.org/doc/html/rfc6749#section-4.4)
>
> The underlying OAuth 2.0 specification

> [card] [RFC 7523: JWT Bearer Assertions](https://datatracker.ietf.org/doc/html/rfc7523)
>
> JWT assertion format specification