# Authorization Extensions
Source: https://modelcontextprotocol.io/extensions/auth/overview

Supplementary authorization mechanisms for the Model Context Protocol

The [ext-auth repository](https://github.com/modelcontextprotocol/ext-auth) contains official MCP extensions that add authorization capabilities beyond the core MCP specification. These extensions address specific real-world scenarios where the standard OAuth 2.0 authorization code flow isn't the right fit.

> [modelcontextprotocol/ext-auth](https://github.com/modelcontextprotocol/ext-auth)
>
> Source code, specifications, and reference implementations for MCP
> authorization extensions.

## Why authorization extensions?

The core MCP specification includes an [authorization framework](/specification/latest/basic/authorization) built on OAuth 2.0. That framework handles the common case well: a user interactively grants an MCP client permission to access a server on the user's behalf.

But not every MCP deployment fits this pattern:

* **Machine-to-machine integrations** don't have a human in the loop. Background services, CI pipelines, and automated workflows need to authenticate without interactive user consent flows.
* **Enterprise environments** often have centralized identity providers (IdPs) that enforce policy across all applications. Requiring employees to authorize each MCP server individually creates friction and bypasses existing security controls.

The ext-auth extensions address these gaps.

## Available extensions

> [OAuth Client Credentials](/extensions/auth/oauth-client-credentials)
>
> Machine-to-machine authentication using the OAuth 2.0 client credentials
> flow. No user interaction required.
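
To show what "no user interaction" means on the wire, here is a minimal sketch of a generic OAuth 2.0 client credentials token request (RFC 6749, section 4.4). It assumes the client authenticates with a shared secret over HTTP Basic and names the MCP server with the RFC 8707 `resource` parameter. The URLs, credentials, and `build_token_request` helper are hypothetical, and the extension specification determines which client authentication methods actually apply.

```python
import base64
from typing import Optional
from urllib.parse import quote_plus, urlencode
from urllib.request import Request


def build_token_request(
    token_endpoint: str,
    client_id: str,
    client_secret: str,
    resource: str,
    scope: Optional[str] = None,
) -> Request:
    """Hypothetical helper: build (but do not send) a token request."""
    # RFC 6749 section 2.3.1: form-encode the ID and secret before Base64.
    credentials = f"{quote_plus(client_id)}:{quote_plus(client_secret)}"
    basic = base64.b64encode(credentials.encode("utf-8")).decode("ascii")

    # Assumption: the MCP server is identified by an RFC 8707 resource URI.
    form = {"grant_type": "client_credentials", "resource": resource}
    if scope:
        form["scope"] = scope

    return Request(
        token_endpoint,
        data=urlencode(form).encode("ascii"),
        headers={
            "Authorization": f"Basic {basic}",
            "Content-Type": "application/x-www-form-urlencoded",
        },
        method="POST",
    )


# Placeholder values; load real secrets from a secret store, not source code.
token_request = build_token_request(
    "https://auth.example.com/token",
    "ci-pipeline",
    "example-secret",
    "https://mcp.example.com/mcp",
)
```

There is no browser redirect or consent screen: the client proves its own identity and sends the returned access token as a bearer token on later MCP requests.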

> [Enterprise-Managed Authorization](/extensions/auth/enterprise-managed-authorization)
>
> Centralized access control via enterprise identity providers. Employees
> access MCP servers through their organization's IdP.
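
One way an IdP can sit in the authorization path is a two-step exchange, sketched here as form bodies only. The sketch assumes the client trades the employee's single sign-on ID token for a signed grant at the IdP (OAuth 2.0 Token Exchange, RFC 8693), then presents that grant to the MCP server's authorization server (JWT bearer grant, RFC 7523). The `id-jag` token type, the parameter set, the URLs, and both helper names are assumptions; client authentication is omitted, and the extension specification defines the exact flow.

```python
from urllib.parse import urlencode


def idp_exchange_form(id_token: str, auth_server: str, mcp_server: str) -> str:
    """Hypothetical step 1: body POSTed to the enterprise IdP's token endpoint."""
    return urlencode({
        "grant_type": "urn:ietf:params:oauth:grant-type:token-exchange",
        "subject_token": id_token,
        "subject_token_type": "urn:ietf:params:oauth:token-type:id_token",
        # Assumption: the IdP issues an identity assertion grant of this type.
        "requested_token_type": "urn:ietf:params:oauth:token-type:id-jag",
        "audience": auth_server,  # who will consume the grant
        "resource": mcp_server,  # which MCP server the employee wants to reach
    })


def access_token_form(grant_jwt: str) -> str:
    """Hypothetical step 2: body POSTed to the MCP authorization server."""
    return urlencode({
        "grant_type": "urn:ietf:params:oauth:grant-type:jwt-bearer",
        "assertion": grant_jwt,
    })


# Placeholder tokens and URLs for illustration only.
step1 = idp_exchange_form(
    "example-id-token", "https://auth.example.com", "https://mcp.example.com/mcp"
)
step2 = access_token_form("example-grant-jwt")
```

Under this design, the IdP enforces organization policy at step 1: if it refuses to issue the grant, the client has nothing to present at step 2.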

## Choosing the right extension

| Scenario | Recommended extension |
| - | - |
| Background service or daemon accessing an MCP server | [OAuth Client Credentials](/extensions/auth/oauth-client-credentials) |
| CI/CD pipeline calling MCP tools | [OAuth Client Credentials](/extensions/auth/oauth-client-credentials) |
| Server-to-server API integration | [OAuth Client Credentials](/extensions/auth/oauth-client-credentials) |
| Enterprise employees accessing MCP servers at work | [Enterprise-Managed Authorization](/extensions/auth/enterprise-managed-authorization) |
| Organization-wide MCP access policy enforcement | [Enterprise-Managed Authorization](/extensions/auth/enterprise-managed-authorization) |
| Standard interactive user authorization | Core MCP spec (no extension needed) |
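
The table roughly reduces to two questions: is a user involved, and does an enterprise IdP govern that user's access? A small sketch of that reading follows. The function and parameter names are hypothetical, and sending every unattended workload to client credentials, even inside an enterprise, is an assumption drawn from the first three rows.

```python
from enum import Enum


class AuthApproach(Enum):
    CLIENT_CREDENTIALS = "OAuth Client Credentials"
    ENTERPRISE_MANAGED = "Enterprise-Managed Authorization"
    CORE_SPEC = "Core MCP spec (no extension needed)"


def recommend(user_present: bool, enterprise_idp_policy: bool) -> AuthApproach:
    """Hypothetical helper mapping a deployment to a recommended approach."""
    # Assumption: daemons, CI/CD, and server-to-server calls have no user,
    # so this check takes priority over the enterprise IdP check.
    if not user_present:
        return AuthApproach.CLIENT_CREDENTIALS
    # Employees whose access is governed centrally by an IdP.
    if enterprise_idp_policy:
        return AuthApproach.ENTERPRISE_MANAGED
    # Ordinary interactive consent is covered by the core specification.
    return AuthApproach.CORE_SPEC
```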

## Client support

Support for authorization extensions varies by client. See the [client matrix](/extensions/client-matrix) for a full breakdown. Both extensions require explicit support from the MCP client; they are never active by default.

## Specification

Both extensions are specified in the [ext-auth repository](https://github.com/modelcontextprotocol/ext-auth/tree/main/specification/stable). They use the standard MCP [extension negotiation](/extensions/overview#negotiation) mechanism. Clients declare support in the `extensions` field of the `io.modelcontextprotocol/clientCapabilities` object they send in each request's `_meta`. Servers advertise support in the capabilities returned by [`server/discover`](/specification/draft/server/discover).
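
A minimal sketch of this negotiation, working on plain JSON-RPC dictionaries. The two extension identifiers, the empty settings objects, the `capabilities.extensions` path in the `server/discover` result, and the helper names are assumptions for illustration. Any other `_meta` fields a real request needs are omitted.

```python
from typing import Any, Iterable

CLIENT_CAPS_KEY = "io.modelcontextprotocol/clientCapabilities"

# Assumed identifiers; confirm them against each extension's specification.
CLIENT_CREDENTIALS = "io.modelcontextprotocol/oauth-client-credentials"
ENTERPRISE_AUTH = "io.modelcontextprotocol/enterprise-managed-authorization"


def build_request(
    request_id: int, method: str, params: dict[str, Any], extensions: Iterable[str]
) -> dict[str, Any]:
    """Hypothetical helper: attach client capabilities to one request's _meta."""
    # Assumption: an empty object means "supported, no extra settings".
    capabilities = {"extensions": {name: {} for name in extensions}}
    # Copy existing _meta entries so the caller's params are not mutated.
    meta = {**params.get("_meta", {}), CLIENT_CAPS_KEY: capabilities}
    return {
        "jsonrpc": "2.0",
        "id": request_id,
        "method": method,
        "params": {**params, "_meta": meta},
    }


def mutual_extensions(
    client_extensions: Iterable[str], discover_result: dict[str, Any]
) -> set[str]:
    """Hypothetical helper: extensions that both sides declare."""
    # Assumption: the server lists extensions under capabilities.extensions.
    server = discover_result.get("capabilities", {}).get("extensions", {})
    return set(client_extensions) & set(server)


supported = [CLIENT_CREDENTIALS, ENTERPRISE_AUTH]
request = build_request(1, "tools/list", {}, supported)

# Example server that advertises only client credentials.
discovered = {"capabilities": {"extensions": {CLIENT_CREDENTIALS: {}}}}
usable = mutual_extensions(supported, discovered)
```

Taking the intersection keeps the extensions opt-in: if either side omits an identifier, the client treats that extension as unavailable.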